# Microsoft 365 connector
Source: https://claude.com/docs/connectors/microsoft/365

Connect SharePoint, OneDrive, Outlook, and Teams to Claude so it can search, analyze, and act on your Microsoft 365 information

The Microsoft 365 connector lets Claude search, analyze, and act on information across SharePoint, OneDrive, Outlook, and Teams, using the access your own Microsoft 365 account already has. It's available on [every Claude plan](https://claude.com/pricing): Free, Pro, Max, Ultra, Team, and Enterprise. Each kind of Microsoft account has its own requirements:

* **Work or school account**: your organization [sets up the connector](/docs/connectors/microsoft/365-setup) first. On Team and Enterprise plans, an Owner or Primary Owner adds it in Claude. On every plan, a Microsoft Entra Global Administrator approves it for your Microsoft organization.
* **Personal account**: on Free, Pro, Max, and Ultra plans, you can connect a personal Microsoft account, such as an Outlook.com, Hotmail, Live, or MSN account. It connects Outlook and OneDrive, and you don't need an administrator to set it up. Team and Enterprise plans support work or school accounts only.
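
These requirements come down to two inputs, your plan and your account type. The following is a minimal sketch of that rule, not a Claude API: the function `admin_steps` and the labels `personal` and `work_or_school` are hypothetical names for illustration.

```python
# Illustrative model only: these names are hypothetical, not a Claude API.
INDIVIDUAL_PLANS = {"Free", "Pro", "Max", "Ultra"}
ORG_PLANS = {"Team", "Enterprise"}


def admin_steps(plan: str, account: str) -> list[str]:
    """Return the administrator steps needed before you can connect."""
    if plan not in INDIVIDUAL_PLANS | ORG_PLANS:
        raise ValueError(f"unknown plan: {plan}")
    if account == "personal":
        if plan in ORG_PLANS:
            raise ValueError("Team and Enterprise support work or school accounts only")
        return []  # No administrator is needed.
    if account == "work_or_school":
        steps = []
        if plan in ORG_PLANS:
            steps.append("Owner or Primary Owner adds the connector in Claude")
        # Entra approval applies on every plan.
        steps.append("Entra Global Administrator approves the connector")
        return steps
    raise ValueError(f"unknown account type: {account}")


print(admin_steps("Pro", "personal"))  # []
```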

> [!NOTE]
>
> In some settings, such as **Auto**, Claude can send mail and change files without asking you first. To approve each change yourself, see [Approve changes in Microsoft 365](#approve-changes-in-microsoft-365) before you start.

By the end of this page, you will have connected your own account and asked Claude a first question that draws on Microsoft 365.

> [!NOTE]
>
> These cases are covered on other pages:
>
> * **Setting up your organization**: see [Set up Microsoft 365 for your organization](/docs/connectors/microsoft/365-setup)
> * **Claude Desktop on third-party inference**: see [Connect to Microsoft 365](/docs/third-party/claude-desktop/connectors-m365)
> * **US government deployments**: see [Set up the Microsoft 365 connector](/docs/government/connectors/microsoft-365)

## Review what Claude can do

All access is delegated: Claude acts on your behalf and can read or change only what your Microsoft 365 account can already read or change.
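
One way to picture delegated access is as a set intersection: an action is possible only if both your account and the connector allow it. This is a simplified sketch, and `delegated_actions` and the action names are hypothetical.

```python
# Hypothetical model of delegated access, not the connector's implementation.
def delegated_actions(user_allows: set[str], connector_allows: set[str]) -> set[str]:
    """Keep only the actions that both the user and the connector permit."""
    return user_allows & connector_allows


# Example: you have read-only access to a document.
user_allows = {"read"}
connector_allows = {"read", "update", "delete"}
print(sorted(delegated_actions(user_allows, connector_allows)))  # ['read']
```

In this model, turning on more connector actions never gives Claude more access than you have.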

### What Claude can do with a work or school Microsoft account

The table lists what Claude can do in each service with a work or school account. The write column applies only when [write actions](#write-actions) are on for your organization.

| Service | Read and search | Write |
| - | - | - |
| **SharePoint and OneDrive** | Search and analyze documents across SharePoint sites and OneDrive libraries | Create, update, copy, move, rename, and delete files in OneDrive and SharePoint |
| **Outlook** | Search email threads and email in your Archive folder, and find meeting times | Send mail, move messages to Deleted Items, and manage drafts, categories, mail filters, and automatic replies; create, update, and delete calendar events, and send invitations to attendees |
| **Teams Calendar** | Review meeting information and read meeting transcripts | None |
| **Teams Chat** | Read channel and chat discussions | Send chat and channel messages |

Claude can't change Teams settings or permissions.

By default, Microsoft doesn't let apps access Teams meeting transcripts. If you want Claude to read them, send [the note on transcript access](https://support.claude.com/en/articles/12542951-set-up-the-microsoft-365-connector#h_0fe490eb1f) to a Teams administrator.

For files and email that an organization blocks by label, see [Block content by sensitivity label](/docs/connectors/microsoft/365-setup#block-content-by-sensitivity-label).

### What Claude can do with a personal Microsoft account

On Free, Pro, Max, and Ultra plans, you can connect a personal Microsoft account. The table lists what Claude can do in each service with a personal account.

| Service | Read and search | Write |
| - | - | - |
| **OneDrive** | Search your own OneDrive, including shared items you've added to it | Create, update, move, rename, and delete files |
| **Outlook** | Search your email and calendar | Draft, send, and organize email, move messages to Deleted Items, manage calendar events, and send invitations to attendees |

A personal account doesn't include SharePoint, Teams, meeting transcripts, mail filters, automatic replies, shared mailboxes or calendars, or finding times when other people are free.
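
To compare the two account types, the file-write cells of both tables can be sketched as a lookup. The names `FILE_WRITES` and `can_write_file` are hypothetical, and the sketch assumes that an action a table doesn't list is unavailable.

```python
# Hypothetical lookup built from the tables; unlisted actions are assumed unavailable.
COMMON = {"create", "update", "move", "rename", "delete"}
FILE_WRITES = {
    "work_or_school": {"SharePoint": COMMON | {"copy"}, "OneDrive": COMMON | {"copy"}},
    "personal": {"OneDrive": COMMON},  # No SharePoint, and copy isn't listed.
}


def can_write_file(account: str, service: str, action: str, org_writes_on: bool = False) -> bool:
    """Return True if the tables list this file action for the account type."""
    # Work or school accounts also need write actions on for the organization.
    if account == "work_or_school" and not org_writes_on:
        return False
    return action in FILE_WRITES[account].get(service, set())


print(can_write_file("personal", "OneDrive", "rename"))  # True
print(can_write_file("work_or_school", "SharePoint", "update"))  # False
```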

## Connect your account

You connect your Microsoft account once, and Claude can then use it in any conversation where you turn the connector on. To connect a personal Microsoft account on a Free, Pro, Max, or Ultra plan, use Claude on the web. Once you've connected Microsoft 365, you can also use it in Claude for iOS and Claude for Android. To connect, follow these steps:

**1. Open the Connectors directory**

Go to the [Connectors directory](https://claude.ai/customize/connectors) in claude.ai.

**2. Connect Microsoft 365**

Find **Microsoft 365** and select it to open its page. Then select the button that connects your account, such as **Connect** or **Add**.

**3. Sign in to Microsoft**

If you're asked which account to connect, select the option that matches your account, **Personal account** or **Work or school account**. Sign in with that account when prompted.

When sign-in finishes and you're back in Claude, Microsoft 365 is in [the list of your connectors](https://claude.ai/customize/connectors/yours), with no **Connect** button. To block individual tools, such as email search, or to disconnect, see [Manage or disconnect a connector](/docs/connectors/getting-started#manage-or-disconnect-a-connector).

> [!NOTE]
>
> When you disconnect a personal account, the permission you gave Claude stays active in your Microsoft account until you [remove it there](https://account.microsoft.com/privacy/app-access).

If you see the message "Your Microsoft Entra admin needs to grant consent for Microsoft 365.", send a Microsoft Entra administrator the link to [Approve the connector in Microsoft Entra](/docs/connectors/microsoft/365-setup#approve-the-connector-in-microsoft-entra). After they approve the connector, connect again.

## Try the connector

In a conversation, select **+** at the lower left of the message box, find **Microsoft 365** under **Connectors** or **Plugins**, and turn it on. Then ask a question that needs Microsoft 365 data, or ask Claude to take an action such as sending an email or updating a file. Claude detects which tools it needs and uses them. For example, ask Claude:

* Find the Q4 strategic planning document in SharePoint
* Summarize email conversations about the product launch
* What discussions happened in Teams about the marketing campaign?
* Draft a reply to the latest email about the vendor contract
* Schedule a 30-minute sync with the design team next week

Examples that name SharePoint or Teams need a work or school account.

Claude's answer draws on the Microsoft 365 content it finds. Requests that change something, such as the last two examples in the list, need [write actions](#write-actions). With a work or school account, your administrators control whether write actions are on. Without them, Claude can still read and search.

### File types Claude can read

Claude can read files such as these in your OneDrive and, with a work or school account, in SharePoint:

* **Microsoft Office**: Word, Excel, and PowerPoint files, including the older `.doc`, `.xls`, and `.ppt` formats
* **PDF**
* **Plain text**: such as `.txt`, `.csv`, and `.json`

> [!NOTE]
>
> OneNote isn't supported. With a work or school account, notebooks show up in search results, but read attempts return a "mime type 'application/msonenote' is not allowed" error. To bring OneNote content into Claude, export pages or sections to Word or PDF in the same library.
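
Before you ask about a set of files, you could sort them by extension. This is a minimal sketch with a hypothetical `triage` function. It assumes the usual modern Office extensions (`.docx`, `.xlsx`, `.pptx`) and `.one` for OneNote sections, which this page doesn't name.

```python
from pathlib import PurePath

# Assumption: .docx, .xlsx, .pptx, and .one are inferred, not listed on this page.
READABLE = {
    ".docx", ".xlsx", ".pptx", ".doc", ".xls", ".ppt",
    ".pdf", ".txt", ".csv", ".json",
}


def triage(filename: str) -> str:
    """Classify a file by extension (hypothetical helper)."""
    suffix = PurePath(filename).suffix.lower()
    if suffix in READABLE:
        return "readable"
    if suffix == ".one":
        return "export to Word or PDF first"
    return "not listed"  # The list of types isn't exhaustive.


print(triage("Q4 plan.PPTX"))  # readable
```

The sketch returns `not listed` rather than "unsupported" because the file types on this page are examples, not a complete list.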

### Shared mailboxes

With a work or school account, Claude can search a shared mailbox, or another person's mailbox, that you have delegate access to in Microsoft 365:

* **Name the mailbox**: give its email address in your request, for example "Search [support@example.com](mailto:support@example.com) for messages about the renewal"
* **Inbox-only access**: if your access covers the inbox and not the whole mailbox, Claude searches the inbox

### Archived email

Claude can search every folder in your primary Outlook mailbox, including its Archive folder. Claude doesn't search the separate Online Archive mailbox (also called the In-Place Archive), so messages that a retention policy has moved there won't appear in results. To work with one of those messages, move it back into a folder in your primary mailbox, or open it in Outlook and paste the content into your chat.
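
What matters is which mailbox holds a message, not the folder's name. The sketch below models that rule with hypothetical names (`Message`, `searchable`, and the mailbox labels) and made-up messages.

```python
from dataclasses import dataclass


@dataclass
class Message:
    """Hypothetical message record for illustration."""
    subject: str
    mailbox: str  # "primary" or "online_archive"
    folder: str


def searchable(messages: list[Message]) -> list[str]:
    """Return subjects of messages in the primary mailbox, in any folder."""
    return [m.subject for m in messages if m.mailbox == "primary"]


messages = [
    Message("Launch plan", "primary", "Inbox"),
    Message("Old contract", "primary", "Archive"),
    Message("Retained memo", "online_archive", "Inbox"),
]
print(searchable(messages))  # ['Launch plan', 'Old contract']
```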

## Write actions

Claude can take actions in Outlook, OneDrive, SharePoint, and Teams, as listed in the write columns of [Review what Claude can do](#review-what-claude-can-do). How you get write actions depends on your account type:

* **Work or school account**: your administrators decide whether you have write actions. If Claude can't take an action you need, send an Owner or your Microsoft administrator the link to [Choose what Claude can do](/docs/connectors/microsoft/365-setup#choose-what-claude-can-do).
* **Personal account**: write actions in Outlook and OneDrive are available once you connect

> [!NOTE]
>
> Claude can't attach files to the drafts it creates, forward a message that has attachments, or send a draft that has attachments. Forward or send those from Outlook.

Write actions are subject to per-user limits.

Some email carries a message header that identifies it as agent-initiated. Which items are tagged depends on your account type:

* **Work or school account**: emails Claude sends include the header. Teams messages, file writes, and calendar writes aren't tagged.
* **Personal account**: emails Claude sends, forwards, or drafts include the header. Drafts Claude didn't create and calendar invitations aren't tagged.
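
The tagging rules can be sketched as a lookup with three outcomes: tagged, not tagged, or not stated on this page. The names `TAGGED` and `is_tagged` and the item labels are hypothetical.

```python
from typing import Optional

# Hypothetical labels; each value restates a rule from this page.
TAGGED = {
    "work_or_school": {
        "sent_email": True,
        "teams_message": False,
        "file_write": False,
        "calendar_write": False,
    },
    "personal": {
        "sent_email": True,
        "forwarded_email": True,
        "draft_by_claude": True,
        "draft_not_by_claude": False,
        "calendar_invitation": False,
    },
}


def is_tagged(account: str, item: str) -> Optional[bool]:
    """Return True or False, or None when this page doesn't say."""
    return TAGGED[account].get(item)


print(is_tagged("work_or_school", "teams_message"))  # False
```

The absence of a header doesn't show that a person made a change, because several kinds of writes are never tagged.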

### Approve permissions added to the connector

If your organization approved the connector before Anthropic added a permission, requests that need the new permission fail with a permission error. Send [the steps to approve added permissions](/docs/connectors/microsoft/365-setup#approve-permissions-added-to-the-connector) to an Owner or your Microsoft administrator.

## Approve changes in Microsoft 365

Once Microsoft 365 is connected, Claude searches and reads without asking by default. To approve each change yourself, such as sending mail or updating a file, check these settings before you ask for a change:

* **Permission mode**: if your message box has this setting, select **Manual**, which can also be labeled **Manually approve**. In Claude for iOS and Android, select **+** to find it. New conversations can start in **Auto**, where Claude can use a **Needs approval** tool without asking unless an automated check flags the action as risky. The check can miss risky actions. If you select **Skip all approvals** in Cowork, you lose that check too.
* **Tool permissions**: go to [your connectors](https://claude.ai/customize/connectors/yours), select **Microsoft 365**, and find **Tool permissions**. Select **Needs approval** for the tools that make changes. If **Always allow** is available and you select it, Claude can use that tool without asking until you select **Needs approval** again. To turn a tool off, select **Blocked**.
* **Scheduled tasks**: each task has its own approval mode, so select **Manual** for a task that uses Microsoft 365. If you select **Allow for all scheduled runs** when Claude asks, later runs can use that tool without asking. To undo that, open the scheduled task, set it to **Manual**, and remove any approval under **Always allowed**.

> [!NOTE]
>
> If the message box shows **Chat** and **Cowork**, a conversation you start in **Chat** doesn't have **Permission mode**, and Claude follows the connector's **Tool permissions** there.

On Team and Enterprise plans, an Owner or Primary Owner can limit these choices. On those plans, Claude can also still ask before it makes a change, even when a tool is set to **Always allow** or the conversation is in **Auto**.

When Claude asks, read the request and select **Allow once** to approve that change. Claude asks again next time.
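
The following is a rough sketch of how **Tool permissions** and **Permission mode** might combine, not how Claude implements them. The function and labels are hypothetical, and it leaves out scheduled tasks and Team and Enterprise limits.

```python
from typing import Optional


def outcome(tool: str, mode: Optional[str], flagged_risky: bool = False) -> str:
    """Hypothetical model. Pass mode=None for a conversation with no Permission mode."""
    if tool == "blocked":
        return "blocked"  # Blocked turns the tool off.
    if tool == "always_allow":
        return "may run without asking"
    # From here on, the tool is set to Needs approval.
    if mode == "skip_all":
        return "may run without asking"  # The risk check is skipped.
    if mode == "auto":
        # Can run without asking unless the automated check flags the action as risky.
        return "does not run without asking" if flagged_risky else "may run without asking"
    return "asks"  # Manual, or no Permission mode.


print(outcome("needs_approval", "auto"))  # may run without asking
print(outcome("needs_approval", "manual"))  # asks
```

**Needs approval** alone isn't enough to see every change: the mode also has to be **Manual** wherever that setting exists.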

## Troubleshooting

If something isn't working, start with the case that matches what you see.

> **Authentication failures**
>
> If sign-in fails, work through these checks:
>
> * Confirm you chose the option that matches your account, **Personal account** or **Work or school account**. Each option accepts only that kind of account.
> * If you have a work or school account and weren't asked which account to connect, confirm you're signing in with that account. Team and Enterprise plans support work or school accounts only.
> * On Free, Pro, Max, and Ultra plans, if you have a personal Microsoft account and weren't asked which account to connect, make sure you're using Claude on the web. Microsoft 365 may also already be connected. To switch between a work or school account and a personal account, go to [your connectors](https://claude.ai/customize/connectors/yours), select **Microsoft 365**, then select **Disconnect**, on the page or in its three-dot menu, and connect again.
> * For a work or school account, also check that your Microsoft 365 license is active and review your organization's third-party app policies
> * If Microsoft keeps asking you to verify or sends you back to sign in, a Conditional Access policy may be blocking the connection. Ask your Microsoft Entra administrator to see [Conditional Access is blocking the connection](https://support.claude.com/en/articles/12542951-set-up-the-microsoft-365-connector#h_c7635fb6e2).
> * Try a different browser, or clear cookies and cache and sign in again

> **Documents not found**
>
> If Claude can't find a document you know exists:
>
> * Confirm you can open the document directly in Microsoft 365
> * Make sure the document is stored in SharePoint or OneDrive, not only on your computer
> * Wait and retry for recently uploaded documents, which can take time to index
> * Search by the exact filename
> * With a work or school account, name the specific SharePoint site
> * If SharePoint's own search finds the document, ask your Microsoft 365 administrator to see [Claude doesn't find files that SharePoint search finds](https://support.claude.com/en/articles/12542951-set-up-the-microsoft-365-connector#h_cfbc8cb240) in the help center

> **Incomplete search results**
>
> If results are partial or miss what you expected:
>
> * Be more specific about what you need
> * Specify locations and date ranges
> * Use exact phrases from the content
> * Break a complex request into simpler questions
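
The tips for incomplete results can be combined into one request that names a location, an exact phrase, and a date range. This is a minimal sketch: `build_request`, its wording, and the sample values are hypothetical, and Claude doesn't require this format.

```python
from datetime import date


def build_request(location: str, topic: str, phrase: str, start: date, end: date) -> str:
    """Compose a specific search request (hypothetical template)."""
    return (
        f'Search {location} for {topic} containing "{phrase}" '
        f"from {start.isoformat()} to {end.isoformat()}"
    )


request = build_request(
    "the Marketing SharePoint site", "documents", "launch checklist",
    date(2025, 10, 1), date(2025, 12, 31),
)
print(request)
```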

## Next steps

* [Set up Microsoft 365 for your organization](/docs/connectors/microsoft/365-setup): add the connector, approve it in Microsoft Entra, and limit what Claude can do
* [Add a connector from the directory](/docs/connectors/getting-started#add-a-connector-from-the-directory): find a connector for another service in the directory and connect it
* [Connectors directory](/docs/connectors/directory): browse verified and community integrations