# Set up Microsoft 365 for your organization
Source: https://claude.com/docs/connectors/microsoft/365-setup

Set up the Microsoft 365 connector: add it for your organization, approve it in Microsoft Entra, and limit who can connect and what Claude can do.

With the Microsoft 365 connector, people in your organization can ask Claude about their Outlook, SharePoint, OneDrive, and Teams content. When write tools are on, Claude can also send mail or update files for them. On [Team and Enterprise plans](https://claude.com/pricing), an Owner adds the connector in Claude. A Microsoft Entra Global Administrator then approves it in Microsoft. The approval can cover permissions to change content, so [choose what Claude can do](#choose-what-claude-can-do) as soon as it's approved.

> [!NOTE]
>
> These cases are covered on other pages:
>
> * **Connecting your own account**: see [Microsoft 365 connector](/docs/connectors/microsoft/365)
> * **Personal Microsoft accounts**: see [What Claude can do with a personal Microsoft account](/docs/connectors/microsoft/365#what-claude-can-do-with-a-personal-microsoft-account)
> * **Claude Desktop on third-party inference**: see [Connect to Microsoft 365](/docs/third-party/claude-desktop/connectors-m365)
> * **US government deployments**: see [Set up the Microsoft 365 connector](/docs/government/connectors/microsoft-365)

## What your organization gets with Microsoft 365

Each person connects their own work or school account, and Claude acts as that person. Claude can reach or change only what that person's Microsoft 365 account can already reach or change. For example, someone who can open a project's SharePoint site can ask Claude to summarize the documents in it.

Claude searches SharePoint with that person's own permissions across your tenant, and you can't limit the connector to specific sites.

For what Claude can do in each service, see [Review what Claude can do](/docs/connectors/microsoft/365#review-what-claude-can-do).

## Who sets up Microsoft 365

Setup takes two roles, which one person can hold:

* **In Claude**: on Team and Enterprise plans, an Owner or Primary Owner adds the connector and limits its tools. On Enterprise plans, a member whose custom role sets **Libraries** to **Can manage** can add the connector and limit its tools too. Free, Pro, Max, and Ultra plans need no setup in Claude.
* **In Microsoft Entra**: on every plan, a Global Administrator approves the connector for your tenant, which is your organization in Microsoft Entra

Each person who connects also needs an active Microsoft 365 account in that tenant.

## Add the connector for your organization

On Team and Enterprise plans, add the connector before anyone connects. To add it, follow these steps:

**1. Find Microsoft 365**

Go to [**Organization settings > Connectors**](https://claude.ai/admin-settings/connectors). If you see **Add**, select it, then **All available**. Otherwise, open the directory from that page. Then find **Microsoft 365**.

**2. Add it for your organization**

Select an option such as **Connect for your team** or **Make available to org members**, which may be under **Admin**.

**3. Confirm the Microsoft Entra setup**

Read **Microsoft Entra Admin setup required**, select **I understand**, and continue.

**Microsoft 365** then appears in your list on the **Connectors** page. Members can connect after a Global Administrator approves the connector. If you aren't a Global Administrator, send [Approve the connector in Microsoft Entra](#approve-the-connector-in-microsoft-entra) to someone who is.

## Approve the connector in Microsoft Entra

A Global Administrator approves the connector once for your tenant. If that person has a Claude account, they can approve it from Claude. If not, they can approve it in Microsoft Entra. If you're the Global Administrator and an Owner sent you a link from Claude, open the link, sign in, review the permissions, and accept.

> [!NOTE]
>
> Approval applies to your whole Microsoft tenant, not only to your Claude organization. Anyone in the tenant who has the connector in Claude can then connect a work account, on any Claude plan. To restrict this to specific people, see [Limit who can connect](#limit-who-can-connect).

### Approve from Claude

Follow these steps as the Global Administrator:

**1. Open the connector**

Go to the [Connectors directory](https://claude.ai/customize/connectors) and select **Microsoft 365**. Then select the button that connects your account, such as **Connect** or **Add**.

**2. Sign in to Microsoft**

If you're asked which account to connect, select **Work or school account**. Sign in with your administrator account.

**3. Approve for your organization**

Review the permissions that Microsoft lists. Select the checkbox that consents on behalf of your organization, and accept.

Your account is then connected, and other people in your tenant can connect without being asked to approve permissions.

### Approve without a Claude account

The connector uses two apps in your tenant, **M365 MCP Client for Claude** and **M365 MCP Server for Claude**. Follow these steps as the Global Administrator to add and approve both:

**1. Add the two apps**

Sign in to [Microsoft Graph Explorer](https://developer.microsoft.com/en-us/graph/graph-explorer). The requests need the `Application.ReadWrite.All` permission, so consent to it in Graph Explorer first. Then send this request to add **M365 MCP Client for Claude**:

```http
POST https://graph.microsoft.com/v1.0/servicePrincipals
Content-Type: application/json

{"appId": "08ad6f98-a4f8-4635-bb8d-f1a3044760f0"}
```

Next, send this request to add **M365 MCP Server for Claude**:

```http
POST https://graph.microsoft.com/v1.0/servicePrincipals
Content-Type: application/json

{"appId": "07c030f6-5743-41b7-ba00-0a6e85f37c17"}
```
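
If you'd rather send both requests from a script, this minimal sketch builds the same two `POST` requests. It assumes you already have a Microsoft Graph access token with `Application.ReadWrite.All`. The names `build_add_request`, `add_apps`, `token`, and `send` are hypothetical.

```python
import json
import urllib.error
import urllib.request

GRAPH = "https://graph.microsoft.com/v1.0"

# App IDs from the two requests in this step.
APPS = {
    "M365 MCP Client for Claude": "08ad6f98-a4f8-4635-bb8d-f1a3044760f0",
    "M365 MCP Server for Claude": "07c030f6-5743-41b7-ba00-0a6e85f37c17",
}


def build_add_request(app_id, token):
    """Hypothetical helper: build the POST that adds one app to the tenant."""
    return urllib.request.Request(
        f"{GRAPH}/servicePrincipals",
        data=json.dumps({"appId": app_id}).encode("utf-8"),
        headers={
            # Assumption: token carries Application.ReadWrite.All.
            "Authorization": f"Bearer {token}",
            "Content-Type": "application/json",
        },
        method="POST",
    )


def add_apps(token, send=urllib.request.urlopen):
    """Hypothetical helper: send both requests, return the HTTP status per app."""
    statuses = {}
    for name, app_id in APPS.items():
        try:
            with send(build_add_request(app_id, token)) as response:
                statuses[name] = response.status
        except urllib.error.HTTPError as error:
            # Record the failure and still try the other app.
            statuses[name] = error.code
    return statuses
```

Calling `add_apps(token)` sends the requests. Microsoft Graph returns `201 Created` when it creates a service principal, so look into any other status before you continue.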

**2. Open the admin consent links**

Replace `YOUR_TENANT_ID` in each link with the Directory (tenant) ID shown in **Entra admin center > Overview**. In your browser, open the link for **M365 MCP Client for Claude**:

```text
https://login.microsoftonline.com/YOUR_TENANT_ID/adminconsent?client_id=08ad6f98-a4f8-4635-bb8d-f1a3044760f0
```

Then open the link for **M365 MCP Server for Claude**:

```text
https://login.microsoftonline.com/YOUR_TENANT_ID/adminconsent?client_id=07c030f6-5743-41b7-ba00-0a6e85f37c17
```
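
To avoid copy errors, you can generate both links from the tenant ID. This minimal sketch assumes you pass the Directory (tenant) ID as a GUID. The name `consent_links` and the all-zero sample ID are hypothetical.

```python
import uuid
from urllib.parse import urlencode

# Client IDs from the two links in this step.
APPS = {
    "M365 MCP Client for Claude": "08ad6f98-a4f8-4635-bb8d-f1a3044760f0",
    "M365 MCP Server for Claude": "07c030f6-5743-41b7-ba00-0a6e85f37c17",
}


def consent_links(tenant_id):
    """Hypothetical helper: return the admin consent link for each app."""
    # Raises ValueError if the value isn't a GUID, such as a leftover placeholder.
    tenant = str(uuid.UUID(tenant_id.strip()))
    base = f"https://login.microsoftonline.com/{tenant}/adminconsent"
    return {
        name: f"{base}?{urlencode({'client_id': app_id})}"
        for name, app_id in APPS.items()
    }


# Hypothetical tenant ID: replace it with your own.
for name, link in consent_links("00000000-0000-0000-0000-000000000000").items():
    print(f"{name}: {link}")
```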

**3. Review the permissions and accept**

The consent screen lists every permission the connector requests, including the ones that let Claude change content. Select **Accept** for each app.

**4. Confirm the approval**

Check the address bar of the page Microsoft sends you to. The approval succeeded when the address contains `admin_consent=True` and has no `error` parameter, even if the page itself shows an error.
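
The address can be long, so this minimal sketch applies the same two conditions to a copied address. It assumes both parameters are in the query string. The name `consent_succeeded` and the `example.com` addresses are hypothetical.

```python
from urllib.parse import parse_qs, urlsplit


def consent_succeeded(address):
    """Hypothetical helper: True if admin_consent=True and there's no error."""
    # keep_blank_values makes an empty "error=" count as an error too.
    params = parse_qs(urlsplit(address).query, keep_blank_values=True)
    return params.get("admin_consent") == ["True"] and "error" not in params


# Hypothetical addresses, for illustration only.
print(consent_succeeded("https://example.com/cb?admin_consent=True"))  # True
print(consent_succeeded("https://example.com/cb?error=access_denied&admin_consent=True"))  # False
```

Parsing the parameters, rather than searching the text for `admin_consent=True`, catches an address that contains both that value and an error.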

When both apps are approved, tell the Owner that people can connect.

## Choose what Claude can do

Claude can use a Microsoft 365 tool when your tenant has approved the Microsoft permission the tool needs. On Team and Enterprise plans, you can also limit or block each tool in Claude. If you set no limit, members choose how Claude uses a tool, except where Anthropic limits or blocks it.

> [!NOTE]
>
> Write tools let Claude change content for your members, such as by sending email or editing files. In Team and Enterprise organizations that first added the connector after November 9, 2026, write tools are on by default. If your organization added it earlier, some or all write tools may already be on. [Check each tool's setting](#set-a-limit-for-each-tool) to see which ones.
>
> To keep Claude read-only, set each write tool to **Blocked**, including any added later.
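
The two checks, Microsoft approval and the tool's setting in Claude, can be modeled as a short sketch. It isn't how Claude implements them, and it leaves out Anthropic's own limits. The `Tool` type and the helper names are hypothetical.

```python
from dataclasses import dataclass
from typing import Optional


@dataclass(frozen=True)
class Tool:
    """Hypothetical record of one connector tool."""
    name: str
    permission: str
    writes: bool
    setting: Optional[str] = None  # None means no organization limit is set


def can_use(tool, approved):
    """A tool needs its permission approved and must not be blocked."""
    return tool.permission in approved and tool.setting != "Blocked"


def unblocked_write_tools(tools):
    """Write tools still to set to Blocked to keep Claude read-only."""
    return [t.name for t in tools if t.writes and t.setting != "Blocked"]


# Connector tools and the permission each one needs.
tools = [
    Tool("search_people", "People.Read", writes=False),
    Tool("teams_list_teams", "Team.ReadBasic.All", writes=False),
    Tool("teams_send_channel_message", "ChannelMessage.Send", True, "Always ask"),
    Tool("teams_create_chat", "Chat.Create", True, "Blocked"),
]
approved = {"People.Read", "ChannelMessage.Send"}

print([t.name for t in tools if can_use(t, approved)])
# ['search_people', 'teams_send_channel_message']
print(unblocked_write_tools(tools))
# ['teams_send_channel_message']
```

The read-only check ignores which permissions are approved, because an unblocked write tool can start working as soon as your tenant approves its permission.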

### Check the Microsoft permissions

On Team and Enterprise plans, Claude can check which permissions your tenant has approved. Run the check after setup, and again when a tool fails with a permission error. To run it, follow these steps:

**1. Open the connector**

Go to [**Organization settings > Connectors**](https://claude.ai/admin-settings/connectors). Open the menu in the **Microsoft 365** row and select **See details**. If you see tabs, open **Tools** or **Configuration**.

**2. Test the permissions**

Select **Test permissions**. If a Microsoft sign-in window opens, sign in with your work or school account. If you see **All permissions approved**, the tools listed there have the permissions they need.

**3. Choose which tools to fix**

If tools are missing permissions, **Fix tool permissions** opens. If it doesn't, select **Review errors**. Keep the tools you want, set the rest to **Blocked**, and then select **Continue**. If you block them all, select **Done**.

**4. Get the permissions approved**

If you're a Microsoft administrator, select **Continue to Microsoft Entra** and accept the permissions there. Otherwise, select **Copy link** and send the message it copies to your Microsoft administrator. Either choice also saves the limits you set on the tools.

An approval can take a few minutes to show in Claude. To check it, select **Test permissions** again.

If the check can't run because your tenant hasn't approved the connector, select **Approve in Microsoft Entra**, or select **Copy link** and send it to your Microsoft administrator. That link covers both of the connector's apps.

### Approve permissions added to the connector

When Anthropic adds a permission to the connector, the feature that needs it fails with a permission error until your tenant approves the permission. For example, listing your teams fails until your tenant approves `Team.ReadBasic.All`. Reconnecting doesn't add the permission, because Microsoft [doesn't show a consent screen again once the tenant has approved the connector](https://learn.microsoft.com/en-us/entra/identity-platform/scopes-oidc#the-default-scope).

To approve only the permissions your tools need, an Owner can [check the Microsoft permissions](#check-the-microsoft-permissions) from Claude. To approve every permission the connector requests, a Global Administrator opens the link for **M365 MCP Server for Claude** in [Approve without a Claude account](#approve-without-a-claude-account) and accepts. Alternatively, they can select **Grant admin consent** on the app's **Permissions** page in the Entra admin center, which approves the same list. That page lists only the permissions your tenant has already approved, so a missing permission doesn't appear there.
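
One way to spot a missing permission is to compare what you need with what the tenant has granted. This minimal sketch assumes the connector's permissions are delegated grants, and that `grants` is the `value` array from the Microsoft Graph request `GET /servicePrincipals/{id}/oauth2PermissionGrants` for **M365 MCP Server for Claude**. The helper names and sample data are hypothetical.

```python
def tenant_approved(grants):
    """Hypothetical helper: permissions approved for the whole tenant."""
    return {
        permission
        for grant in grants
        # AllPrincipals is admin consent; Principal is one person's own grant.
        if grant["consentType"] == "AllPrincipals"
        # scope is a space-separated list of permission names.
        for permission in grant["scope"].split()
    }


def missing_permissions(grants, needed):
    """Hypothetical helper: needed permissions the tenant hasn't approved."""
    return sorted(set(needed) - tenant_approved(grants))


# Hypothetical sample data, trimmed to the fields used here.
grants = [
    {"consentType": "AllPrincipals", "scope": "Mail.Read Mail.ReadWrite"},
    {"consentType": "Principal", "scope": "Team.ReadBasic.All"},
]

print(missing_permissions(grants, ["Mail.Read", "Team.ReadBasic.All"]))
# ['Team.ReadBasic.All']
```

In the sample, one person holds `Team.ReadBasic.All` through their own grant, so it still counts as missing for the tenant.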

### Set a limit for each tool

On Team and Enterprise plans, you can limit each tool for everyone in your organization. To set a limit, follow these steps:

**1. Open the connector**

Go to [**Organization settings > Connectors**](https://claude.ai/admin-settings/connectors). Open the menu in the **Microsoft 365** row and select **See details**. If you see tabs, open **Tools** or **Configuration**.

**2. Find the tools**

Find **Tool permission restrictions** or **Tool permissions**. If no tools are listed, connect your own Microsoft account first.

**3. Set each limit**

Select one of the buttons in a tool's row. Hover over a button to see its name:

* **Always allow**: members can choose how Claude uses the tool, as far as your other settings and Anthropic's limits allow, and in **Auto** Claude can use it without asking. If a member chose **Always allow** for the tool before, Claude can stop asking them right away.
* **Always ask** (previously **Needs approval**): in a conversation, Claude asks at least the first time it uses the tool, and members can't choose **Always allow** for it
* **Blocked**: Claude can't use the tool through this connector for any member

Members can choose something stricter for themselves. To turn on a tool that's blocked, select **Always ask** or **Always allow** for it. To undo your choice, select **X** (**Use connector default**) in the tool's row.
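
One way to read these rules is that the stricter of the two choices applies. This minimal sketch ranks both choices on the three settings above. It leaves out your other settings and Anthropic's limits. The name `effective_setting` and its parameters are hypothetical.

```python
# Higher numbers are stricter.
STRICTNESS = {"Always allow": 0, "Always ask": 1, "Blocked": 2}


def effective_setting(org_limit, member_choice, connector_default):
    """Hypothetical helper: return the stricter of the limit and the member's choice."""
    # None stands for "Use connector default".
    limit = connector_default if org_limit is None else org_limit
    # Limits are "Always allow", "Always ask", or "Blocked".
    return max(limit, member_choice, key=STRICTNESS.__getitem__)


print(effective_setting("Always ask", "Always allow", "Always allow"))  # Always ask
print(effective_setting("Always allow", "Blocked", "Always allow"))  # Blocked
```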

When a tool is set to **Always ask**, scheduled tasks in the cloud may wait for approval or finish without using it. To keep scheduled tasks from using a tool, select **Blocked**.

To show members when Claude asks for approval before it acts, share [Approve changes in Microsoft 365](/docs/connectors/microsoft/365#approve-changes-in-microsoft-365).

### Block content by sensitivity label

Sensitivity label blocking is available on Enterprise plans, with some exceptions. A Claude Owner or Primary Owner connects the organization's Microsoft Entra tenant and chooses Microsoft Purview sensitivity labels under [**Organization settings > Data and privacy**](https://claude.ai/admin-settings/data-privacy-controls). The connector then refuses these items for everyone who connects with a work or school account from that tenant:

* Word, Excel, PowerPoint, PDF, and MP4 files in SharePoint and OneDrive that have one of those labels
* Outlook email that has one of those labels
* Items it checks whose label it can't determine

If Microsoft reports no label for a labeled file, Claude can still read that file.
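
A label the connector can't determine and a label Microsoft doesn't report lead to opposite results. This minimal sketch models that difference and isn't the connector's implementation. The connector checks labels on the listed item types, and while your list has at least one label, it also refuses OneNote, Loop, and Whiteboard items regardless of their label. The names `is_refused` and `UNDETERMINED`, the item kinds, and the label names are hypothetical.

```python
# Label blocking checks the label on these item types.
CHECKED_KINDS = {"word", "excel", "powerpoint", "pdf", "mp4", "email"}

# Refused regardless of label while the list has at least one label.
ALWAYS_REFUSED_KINDS = {"onenote", "loop", "whiteboard"}

# Hypothetical marker for a check that couldn't determine the label.
UNDETERMINED = object()


def is_refused(kind, label, blocked_labels):
    """Hypothetical model: True if label blocking refuses the item."""
    if kind in ALWAYS_REFUSED_KINDS:
        return bool(blocked_labels)
    if kind not in CHECKED_KINDS:
        return False
    if label is UNDETERMINED:
        return True  # an unknown label is refused
    if label is None:
        return False  # Microsoft reported no label, so the item stays readable
    return label in blocked_labels


blocked = {"Highly Confidential"}  # hypothetical label name

print(is_refused("pdf", "Highly Confidential", blocked))  # True
print(is_refused("email", UNDETERMINED, blocked))  # True
print(is_refused("word", None, blocked))  # False
```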

For the settings to check and what label blocking doesn't cover, see [Block files and email from Claude by sensitivity label](https://support.claude.com/en/articles/18549037) in the help center.

## Limit who can connect

After your tenant approves the connector, you can choose which people in it can connect. Follow these steps as a Microsoft Entra administrator:

**1. Open the app**

Go to the [Microsoft Entra admin center](https://entra.microsoft.com), open **Enterprise applications**, and select **M365 MCP Server for Claude**. If it isn't in the list, remove the application type filter.

**2. Assign people**

Under **Users and groups**, add the people or groups who can connect.

**3. Require assignment**

Open **Properties** and set **Assignment required?** to **Yes**.

**4. Repeat for the second app**

Do the same for **M365 MCP Client for Claude**, with the same people and groups.

To let everyone in your tenant connect again, set **Assignment required?** to **No** for both apps.

## Revoke a Microsoft permission

You can revoke permissions your tenant approved, such as the three Claude needs to start chats and send messages in Teams: `ChatMessage.Send`, `ChannelMessage.Send`, and `Chat.Create`.

> [!NOTE]
>
> Before you revoke a permission, check these points:
>
> * **Another permission can cover the same tool**: for example, Outlook search can keep working through `Mail.ReadWrite` after you revoke `Mail.Read`
> * **The admin consent links bring every permission back**: to undo a revocation, open a link or select **Grant admin consent**. Either one approves every permission the connector requests, so afterward, revoke again the ones you want to leave out.
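
To see whether a revocation stops a tool, check what remains approved afterward. This minimal sketch uses the Outlook search example above, which can keep working through `Mail.ReadWrite` after you revoke `Mail.Read`, and `teams_send_channel_message`, which needs `ChannelMessage.Send`. The name `still_working` is hypothetical.

```python
# Permissions that can cover each tool.
COVERED_BY = {
    "Outlook search": {"Mail.Read", "Mail.ReadWrite"},
    "teams_send_channel_message": {"ChannelMessage.Send"},
}


def still_working(approved, revoked):
    """Hypothetical helper: tools that keep at least one covering permission."""
    remaining = set(approved) - set(revoked)
    return sorted(tool for tool, perms in COVERED_BY.items() if perms & remaining)


approved = {"Mail.Read", "Mail.ReadWrite", "ChannelMessage.Send"}

print(still_working(approved, {"Mail.Read", "ChannelMessage.Send"}))
# ['Outlook search']
```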

Follow these steps as a Microsoft Entra administrator:

**1. Open the app's permissions**

Go to the [Microsoft Entra admin center](https://entra.microsoft.com), open **Enterprise applications**, and select **M365 MCP Server for Claude**. If it isn't in the list, remove the application type filter. Then open **Permissions**.

**2. Revoke the permission**

On the **Admin consent** tab, find the permission under **Microsoft Graph**. Open the menu next to it, select **Revoke permission**, and confirm.

This revokes the permission for your tenant. People listed on the **User consent** tab keep their own grants, which you remove with [Microsoft Graph or PowerShell](https://learn.microsoft.com/en-us/entra/identity/enterprise-apps/manage-application-permissions).
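
For the Microsoft Graph route, this minimal sketch lists the requests that remove one permission from those individual grants, without sending them. It assumes `grants` holds the app's `oauth2PermissionGrant` objects, where `consentType` is `Principal` for one person's grant. The name `revoke_requests` and the sample data are hypothetical.

```python
GRAPH = "https://graph.microsoft.com/v1.0"


def revoke_requests(grants, permission):
    """Hypothetical helper: (method, url, body) tuples for individual grants."""
    requests = []
    for grant in grants:
        scopes = grant["scope"].split()
        # Skip tenant-wide grants and grants that don't include the permission.
        if grant["consentType"] != "Principal" or permission not in scopes:
            continue
        url = f"{GRAPH}/oauth2PermissionGrants/{grant['id']}"
        remaining = [scope for scope in scopes if scope != permission]
        if remaining:
            # Keep the person's other permissions.
            requests.append(("PATCH", url, {"scope": " ".join(remaining)}))
        else:
            # Nothing is left, so remove the whole grant.
            requests.append(("DELETE", url, None))
    return requests


# Hypothetical sample data, trimmed to the fields used here.
grants = [
    {"id": "a", "consentType": "AllPrincipals", "scope": "Mail.Read"},
    {"id": "b", "consentType": "Principal", "scope": "Mail.Read Chat.Create"},
    {"id": "c", "consentType": "Principal", "scope": "Chat.Create"},
]

for request in revoke_requests(grants, "Chat.Create"):
    print(request)
```

Review the list before you send anything, because each `PATCH` replaces the grant's whole `scope` value.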

A tool that needs a revoked permission can fail with an error, such as "Failed to call tool". To keep Claude from trying the tool on a Team or Enterprise plan, also [set the tool to **Blocked**](#set-a-limit-for-each-tool).

## Check your Microsoft 365 setup

Try the connector before you announce it, or ask a member to. To check your setup, follow these steps:

**1. Connect an account**

Follow [Connect your account](/docs/connectors/microsoft/365#connect-your-account) with a work or school account.

**2. Ask about something you can check**

Start a new conversation. Select **+**, find **Microsoft 365** under **Connectors** or **Plugins**, and turn it on. Then ask Claude to find a document you know is in SharePoint. Compare the answer with SharePoint.

**3. Try a write action**

If write tools are on, ask Claude, "Draft an email to myself, but don't send it." Then look for the draft in Outlook.

If Claude finds the document and the draft is in Outlook, share [Microsoft 365 connector](/docs/connectors/microsoft/365) with your members so they can connect too. If either request fails on a Team or Enterprise plan, [check the Microsoft permissions](#check-the-microsoft-permissions).

## Remove Microsoft 365

To remove the connector for everyone in a Team or Enterprise organization, go to [**Organization settings > Connectors**](https://claude.ai/admin-settings/connectors) and open the menu in the **Microsoft 365** row. Select the option that removes it, such as **Remove from your team** or **Remove from your organization**, and confirm. To bring it back, [add it again](#add-the-connector-for-your-organization) and check your tool limits.

## Next steps

* [Microsoft 365 connector](/docs/connectors/microsoft/365): connect an account, see what Claude can do, and choose when it asks first
* [Microsoft 365 connector security guide](https://support.claude.com/en/articles/12684923-microsoft-365-connector-security-guide): read how the connector handles sign-in, Conditional Access, and data
* [Set up the Microsoft 365 connector](https://support.claude.com/en/articles/12542951-set-up-the-microsoft-365-connector): check the changes to write tools, and troubleshoot the connector